# Connectors

## How tool references work

Plugin files use `~~category` as a placeholder for whatever tool the user connects in that category. For example, `~~HRIS` might mean Workday, BambooHR, or any other HRIS with an MCP server.
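
As a rough mental model, a placeholder behaves like a lookup from category to connected tool. The minimal sketch below assumes plain string substitution, which is only an illustration and not necessarily how placeholders are resolved in practice. The `resolve_placeholders` helper, the `connected` mapping, and the sample step are all hypothetical.

```python
import re


def resolve_placeholders(text, connected):
    """Hypothetical helper: swap each ~~category for the user's connected tool."""
    if not connected:
        return text
    # Match known category names (longest first), since some contain spaces.
    names = sorted(connected, key=len, reverse=True)
    pattern = re.compile(r"~~(" + "|".join(map(re.escape, names)) + r")\b")
    # Placeholders for categories missing from the mapping are left untouched.
    return pattern.sub(lambda match: connected[match.group(1)], text)


# Assumption: this user has connected BambooHR and Notion.
connected = {"HRIS": "BambooHR", "knowledge base": "Notion"}
step = "Look up the employee in ~~HRIS, then check the policy in ~~knowledge base."
print(resolve_placeholders(step, connected))
# Look up the employee in BambooHR, then check the policy in Notion.
```

Pointing `HRIS` at Workday instead would change the result without touching the workflow text.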

Plugins are **tool-agnostic**: they describe workflows in terms of categories (HRIS, ATS, email, etc.) rather than specific products. The `.mcp.json` file pre-configures specific MCP servers, but any MCP server in the same category works.
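
Bringing your own tool might amount to adding one more entry to that file. This is a minimal sketch, assuming `.mcp.json` keeps its servers under a top-level `mcpServers` key with `type` and `url` fields per entry. The `add_server` helper, the server names, and the URLs are hypothetical placeholders.

```python
import json


def add_server(config, name, url):
    """Hypothetical helper: return a copy of config with one more server entry."""
    # Assumed layout: {"mcpServers": {name: {"type": ..., "url": ...}}}
    servers = dict(config.get("mcpServers", {}))
    servers[name] = {"type": "http", "url": url}
    return {**config, "mcpServers": servers}


# Hypothetical existing config with a single pre-configured chat server.
config = {"mcpServers": {"chat-tool": {"type": "http", "url": "https://chat.example.com/mcp"}}}

# Add a hypothetical HRIS server; the existing entry is kept.
updated = add_server(config, "my-hris", "https://hris.example.com/mcp")
print(json.dumps(updated, indent=2))
```

The plugin's workflow files would not need to change, since they refer only to `~~HRIS`.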

## Connectors for this plugin

| Category | Placeholder | Included servers | Other options |
|----------|-------------|-----------------|---------------|
| ATS | `~~ATS` | — | Greenhouse, Lever, Ashby, Workable |
| Calendar | `~~calendar` | Google Calendar | Microsoft 365 |
| Chat | `~~chat` | Slack | Microsoft Teams |
| Email | `~~email` | Gmail, Microsoft 365 | — |
| HRIS | `~~HRIS` | — | Workday, BambooHR, Rippling, Gusto |
| Knowledge base | `~~knowledge base` | Notion, Atlassian (Confluence) | Guru, Coda |
| Compensation data | `~~compensation data` | — | Pave, Radford, Levels.fyi |
