# HR Plugin

A people operations plugin designed primarily for [Cowork](https://claude.com/product/cowork), Anthropic's agentic desktop application, though it also works in Claude Code. It helps with recruiting, onboarding, performance management, policy guidance, and compensation analysis. Any HR team can use it: it works standalone with the details you provide, and gets supercharged when you connect your HR information system (HRIS), applicant tracking system (ATS), and other tools.

## Installation

```bash
claude plugin marketplace add anthropics/knowledge-work-plugins
claude plugin install human-resources@knowledge-work-plugins
```

## Commands

Explicit workflows you invoke with a slash command:

| Command | Description |
|---|---|
| `/draft-offer` | Draft an offer letter with compensation details, start date, and terms |
| `/onboarding` | Generate an onboarding checklist and first-week plan for a new hire |
| `/performance-review` | Structure a performance review — self-assessment prompts, manager template, calibration prep |
| `/policy-lookup` | Find and explain company policies — PTO, benefits, expense, travel, remote work |
| `/comp-analysis` | Analyze compensation data — benchmarking, band placement, equity refresh modeling |
| `/people-report` | Generate headcount, attrition, diversity, or org health reports |

All commands work **standalone** (you provide the context and details) and get **supercharged** with Model Context Protocol (MCP) connectors, which supply that context from your existing tools.

## Skills

Domain knowledge Claude uses automatically when relevant:

| Skill | Description |
|---|---|
| `recruiting-pipeline` | Track and manage the recruiting pipeline across the source, screen, interview, and offer stages |
| `employee-handbook` | Answer questions about company policies, benefits, and procedures |
| `compensation-benchmarking` | Benchmark compensation against market data — base, equity, total comp |
| `org-planning` | Plan headcount, design the org, and optimize team structure |
| `people-analytics` | Analyze workforce data — attrition trends, engagement signals, diversity metrics |
| `interview-prep` | Create structured interview plans — competency-based questions, scorecards, debrief templates |

## Example Workflows

### Drafting an Offer

```
/draft-offer
```

Provide the role, level, location, and compensation details. Get a complete offer letter draft with terms, an equity breakdown, and a benefits summary.

### Onboarding a New Hire

```
/onboarding
```

Provide the new hire's name, role, team, and start date. Get a comprehensive onboarding checklist, first-week calendar, tool access list, and buddy assignment template.

### Preparing for Performance Reviews

```
/performance-review
```

Get templates for self-assessments, manager reviews, and calibration. Claude helps you structure feedback that's specific, actionable, and fair.

### Understanding Benefits

Just ask naturally:

```
What's our parental leave policy?
```

The `employee-handbook` skill triggers automatically and searches your connected knowledge base for the answer. If no knowledge base is connected, paste the relevant handbook content instead.

### Compensation Benchmarking

```
/comp-analysis
```

Upload compensation data as a CSV or describe your bands. Get market comparisons, band placement analysis, and recommended adjustments.
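
As a rough idea of what an upload might look like and what band placement measures, here is a minimal sketch using two common metrics: compa-ratio (salary divided by the band midpoint) and range penetration (how far the salary sits between the band minimum and maximum). The file name, column names, values, and the `band_placement` helper are all hypothetical. The plugin may accept other layouts and report different metrics.

```bash
# Hypothetical upload: file name, columns, and values are placeholders.
cat > comp_data.csv <<'EOF'
employee_id,level,base_salary,band_min,band_mid,band_max
E001,L3,110000,100000,125000,150000
E002,L4,160000,130000,160000,190000
E003,L4,195000,130000,160000,190000
EOF

# Hypothetical helper: prints one placement line per employee.
# Assumes unquoted fields and band_max greater than band_min.
band_placement() {
  awk -F, 'NR > 1 {
    compa = $3 / $5                              # salary / band midpoint
    penetration = ($3 - $4) / ($6 - $4) * 100    # 0 at band min, 100 at band max
    status = "in band"
    if ($3 < $4) status = "below band"
    if ($3 > $6) status = "above band"
    printf "%s compa=%.2f penetration=%.0f%% %s\n", $1, compa, penetration, status
  }' "$1"
}

band_placement comp_data.csv
# E001 compa=0.88 penetration=20% in band
# E002 compa=1.00 penetration=50% in band
# E003 compa=1.22 penetration=108% above band
```

Using employee IDs instead of names keeps names out of the file you upload.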

## Standalone + Supercharged

Every command and skill works without any integrations:

| What You Can Do | Standalone | Supercharged With |
|-----------------|------------|-------------------|
| Draft offers | Provide details manually | HRIS, ATS for auto-fill |
| Onboarding checklists | Describe your process | HRIS, knowledge base for templates |
| Performance reviews | Manual input | HRIS for review history |
| Policy lookup | Paste handbook content | Knowledge base |
| Comp analysis | Upload CSV, describe bands | Compensation data MCP |
| People reports | Upload data | HRIS for live data |
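
For a standalone people report, a small per-team summary may be enough to upload. The sketch below builds one and spot-checks it, assuming the common definition of attrition as departures divided by average headcount over the period. The file name, columns, values, and the `attrition_by_team` helper are hypothetical, and the plugin may define attrition differently.

```bash
# Hypothetical upload: file name, columns, and values are placeholders.
cat > headcount.csv <<'EOF'
team,headcount_start,headcount_end,departures
Engineering,40,44,4
Sales,20,20,3
EOF

# Hypothetical helper. Assumed definition:
# attrition = departures / average of starting and ending headcount.
attrition_by_team() {
  awk -F, 'NR > 1 {
    average = ($2 + $3) / 2
    printf "%s attrition=%.1f%%\n", $1, $4 / average * 100
  }' "$1"
}

attrition_by_team headcount.csv
# Engineering attrition=9.5%
# Sales attrition=15.0%
```

Dividing by the average rather than the ending headcount avoids understating attrition on teams that grew during the period.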

## MCP Integrations

> If you see unfamiliar placeholders or need to check which tools are connected, see [CONNECTORS.md](CONNECTORS.md).

Connect your tools so Claude can work with their data directly instead of relying on manual input:

| Category | Examples | What It Enables |
|---|---|---|
| **HRIS** | Workday, BambooHR, Rippling | Employee data, org structure, PTO balances |
| **ATS** | Greenhouse, Lever, Ashby | Candidate pipeline, interview schedules, offer tracking |
| **Compensation** | Pave, Radford | Market benchmarks, comp band data |
| **Chat** | Slack, Teams | Team announcements, candidate coordination |
| **Calendar** | Google Calendar, Microsoft 365 | Interview scheduling, onboarding calendar |
| **Email** | Gmail, Microsoft 365 | Offer letters, candidate communications |

See [CONNECTORS.md](CONNECTORS.md) for the full list of supported integrations.

## Settings

Create a `settings.local.json` file to personalize the plugin with your company details:

- **Cowork**: Save it in any folder you've shared with Cowork (via the folder picker). The plugin finds it automatically.
- **Claude Code**: Save it at `human-resources/.claude/settings.local.json`.

```json
{
  "company": "Your Company",
  "headquarters": "City, State",
  "employeeCount": 500,
  "benefits": {
    "healthInsurance": "Provider Name",
    "pto": "Unlimited / X days",
    "parentalLeave": "X weeks"
  },
  "compensation": {
    "currency": "USD",
    "equityType": "RSU / Options",
    "vestingSchedule": "4 years, 1 year cliff"
  }
}
```

The plugin will ask you for this information interactively if it's not configured.
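
For Claude Code, one way to create the file is sketched below. It assumes you run it from the directory that contains `human-resources/`. The company values are hypothetical stand-ins that show each placeholder (such as `RSU / Options`) resolved to a single choice.

```bash
# Assumption: the current directory contains human-resources/.
settings="human-resources/.claude/settings.local.json"

# Create the .claude directory if it does not exist yet.
mkdir -p "$(dirname "$settings")"

# Write the file only when it is missing, so existing settings are kept.
# All values below are hypothetical; replace them with your own.
if [ ! -e "$settings" ]; then
  cat > "$settings" <<'EOF'
{
  "company": "Example Co",
  "headquarters": "Austin, TX",
  "employeeCount": 500,
  "benefits": {
    "healthInsurance": "Example Health",
    "pto": "20 days",
    "parentalLeave": "12 weeks"
  },
  "compensation": {
    "currency": "USD",
    "equityType": "RSU",
    "vestingSchedule": "4 years, 1 year cliff"
  }
}
EOF
fi
```

If Python is installed, `python3 -m json.tool human-resources/.claude/settings.local.json` checks that the file is valid JSON after you edit it.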
